# Daily brief: a scheduled agent that tells you what changed

An agent that briefs you every weekday morning. It reads your Slack channels and GitHub pull requests, works out what you would act on today, and posts one short brief to a Slack channel. It runs on [Claude Managed Agents](https://platform.claude.com/docs/en/managed-agents/overview) as a [scheduled deployment](https://platform.claude.com/docs/en/managed-agents/scheduled-deployments), so there is no server to keep alive: the agent, its sandbox, its schedule, its memory, its spending cap and its credential vault are all defined in six files applied with [`ant apply`](https://platform.claude.com/docs/en/cli-sdks-libraries/cli/apply).

Most of the design is about failing well when nobody is watching. Each source has a bookmark, so a late or skipped run loses nothing. A ledger keeps the agent from repeating yesterday's items. A source it could not read is reported as unreadable, never as a quiet day. The post is confirmed before anything is recorded. Your preferences live in a store the agent reads every run and cannot edit.
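
The ledger idea fits in a few lines. This is a minimal sketch, assuming one item ID per ledger line; that format, the `new_items` helper and the `pr-12` style IDs are hypothetical, and the agent's real ledger may look different.

```bash
# Hypothetical helper. Assumes the ledger holds one item ID per line.
# new_items <ledger file>: reads IDs on stdin, prints those not yet in the ledger.
new_items() {
  while IFS= read -r item; do
    # -x matches the whole line, -F treats the ID as a literal string.
    # A missing ledger makes grep fail, so every item counts as new.
    grep -qxF -- "$item" "$1" 2>/dev/null || printf '%s\n' "$item"
  done
}

ledger=$(mktemp)
printf '%s\n' pr-12 > "$ledger"                    # reported yesterday
printf '%s\n' pr-12 pr-13 | new_items "$ledger"    # prints pr-13
rm -f "$ledger"
```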

## Quickstart

You need `jq` and the [`ant` CLI](https://platform.claude.com/docs/en/cli-sdks-libraries/cli) (2.0 or later), authenticated with either `ant auth login` or an `ANTHROPIC_API_KEY`.
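
One quick way to confirm both tools are on your `PATH`, using a hypothetical `require` helper that is not part of this repository. It does not check the `ant` version or whether you are signed in.

```bash
# Hypothetical helper: names each missing tool on stderr, fails if any is missing.
require() {
  missing=0
  for tool in "$@"; do
    command -v "$tool" >/dev/null 2>&1 || { echo "missing: $tool" >&2; missing=1; }
  done
  return "$missing"
}

require ant jq || echo "install the missing tools before continuing"
```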

1. **Create the Slack app** (one click, then Install to Workspace):

   <!-- This link is slack/manifest.yaml, URL-encoded. After editing the manifest, regenerate it with:
        echo "https://api.slack.com/apps?new_app=1&manifest_yaml=$(jq -rRs @uri slack/manifest.yaml)" -->
   [Create the Slack app](https://api.slack.com/apps?new_app=1&manifest_yaml=display_information%3A%0A%20%20name%3A%20Daily%20brief%0A%20%20description%3A%20Posts%20one%20short%20brief%20each%20weekday%20morning.%0Afeatures%3A%0A%20%20bot_user%3A%0A%20%20%20%20display_name%3A%20Daily%20brief%0A%20%20%20%20always_online%3A%20false%0A%20%20app_home%3A%0A%20%20%20%20home_tab_enabled%3A%20false%0A%20%20%20%20messages_tab_enabled%3A%20true%0A%20%20%20%20messages_tab_read_only_enabled%3A%20true%0Aoauth_config%3A%0A%20%20scopes%3A%0A%20%20%20%20bot%3A%0A%20%20%20%20%20%20-%20channels%3Ahistory%0A%20%20%20%20%20%20-%20chat%3Awrite%0Asettings%3A%0A%20%20org_deploy_enabled%3A%20false%0A%20%20socket_mode_enabled%3A%20false%0A%20%20token_rotation_enabled%3A%20false%0A)

   Copy the **Bot User OAuth Token** (`xoxb-...`) from OAuth & Permissions. In Slack, `/invite @Daily brief` into each channel it should read and into the channel it should post to. Those invitations are the bot's only access.

2. **Create a GitHub token**: a [fine-grained personal access token](https://github.com/settings/personal-access-tokens/new) with read-only access (Contents: read, Pull requests: read) to the repositories you want covered. Keep it read-only: the agent runs every GitHub tool without asking.

3. **Set up**:

   ```bash
   cp .env.example .env        # put the two tokens in it
   agents/setup.sh
   ```

   One `ant apply` creates the agent, environment, memory stores, vault and deployment in your workspace; the script then adds the two credentials to the vault (no secret ever passes through `ant apply`), attaches the vault to the deployment, and pauses the schedule.

4. **Write your preferences**: the agent reads `/preferences.md` from the read-only `preferences` store at the start of every run, and `ant apply` creates the store but not the file.

   ```bash
   cp preferences.example.md preferences.md    # who you are, your channel IDs, repositories, destination channel, length cap
   scripts/seed-preferences.sh preferences.md
   ```

   Later edits take effect on the next run: change the file and seed it again.

5. **Try a run**: `scripts/run.sh` starts one now, waits, and prints the agent's last message, any source it could not read, and the run record it wrote. When a run looks right, turn the schedule on:

   ```bash
   ant beta:deployments unpause --deployment-id <the depl_ id setup printed>
   ```
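
Because the invitations in step 1 are the bot's only access, it can save a run to check them from your own shell first. This is a minimal sketch using Slack's `conversations.history` method. It assumes you have exported the real `xoxb-...` token as `SLACK_BOT_TOKEN`, and `can_read` is a hypothetical helper, not one of the scripts here.

```bash
# Hypothetical helper. Assumes SLACK_BOT_TOKEN holds the real bot token.
# can_read <channel ID>: succeeds if the bot can read one message of history.
can_read() {
  body=$(curl -sS https://slack.com/api/conversations.history \
    -H "Authorization: Bearer $SLACK_BOT_TOKEN" \
    --data-urlencode "channel=$1" \
    --data-urlencode "limit=1") || return 1
  case $body in
    *'"ok":true'* | *'"ok": true'*) echo "$1: readable" ;;
    # Print Slack's response so its error code is visible.
    *) echo "$1: $body" >&2; return 1 ;;
  esac
}
```

Run `can_read <channel ID>` for each channel in `preferences.md`. A `not_in_channel` error means the `/invite` is missing.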

## How a run works

The run steps are the body of [`agents/daily-brief/agent.md`](agents/daily-brief/agent.md) and are worth reading in full. In short:

1. Read `preferences.md` fresh. If it says stop, stop.
2. Read the state: `bookmarks.json` (where each source was last read), `ledger.md` (what was already reported), `notes.md`, and the last run record.
3. Read each source from ten minutes before its bookmark. A source that fails keeps its bookmark and is named in the brief as unreadable.
4. Decide: an item earns a line only if you would act on it today.
5. Verify every item against its live source just before posting.
6. Write the brief within the length cap, with one line for gaps such as unreadable sources.
7. Check whether today's edition is already in the channel. If it is not, post it, and count it as posted only when Slack's response body has `"ok": true` and a `ts`.
8. Only then move the bookmarks, add ledger lines, and write `runs/<date>.md`.
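
The bookmark rules in steps 3 and 8 can be sketched as below. The agent follows these rules from its prompt rather than from a script, so the function and variable names are hypothetical. The sample times are plain numbers of seconds, and reading and writing `bookmarks.json` is left out.

```bash
OVERLAP=600   # ten minutes, in seconds

# Hypothetical. read_source <bookmark> <now> <fetch command...>
# Calls the fetch command with the window start as its last argument and
# sets ITEMS, STATUS and NEXT_BOOKMARK. Nothing is saved yet.
read_source() {
  bookmark=$1
  now=$2
  shift 2
  if ITEMS=$("$@" "$((bookmark - OVERLAP))"); then
    STATUS=ok
    NEXT_BOOKMARK=$now
  else
    ITEMS=""
    STATUS=unreadable          # named in the brief, never a quiet day
    NEXT_BOOKMARK=$bookmark    # a failed source keeps its bookmark
  fi
}

# Hypothetical. bookmark_to_save <posted: yes|no> <old> <next>
# The bookmark moves only after the post is confirmed.
bookmark_to_save() {
  if [ "$1" = yes ]; then echo "$3"; else echo "$2"; fi
}

fake_fetch() { echo "items since $1"; }   # stand-in for a real source
read_source 10000 20000 fake_fetch
echo "$STATUS: $ITEMS"                       # ok: items since 9400
bookmark_to_save no 10000 "$NEXT_BOOKMARK"   # 10000
```

The overlap means some items are read twice, which is harmless as long as the ledger filters out what was already reported.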

Slack is called from the sandbox shell with `curl`. The bot token is a [vault](https://platform.claude.com/docs/en/managed-agents/vaults) credential: the agent sees a placeholder in `$SLACK_BOT_TOKEN`, and the real token is substituted at egress on requests to `slack.com` only. GitHub goes through its MCP server with the read-only token from the same vault.
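
A post-and-confirm call along those lines might look like this minimal sketch, which uses Slack's `chat.postMessage` method. The `post_brief` name is hypothetical and the agent's actual commands may differ. It matches the response with `case` and `sed` so it does not assume `jq` is in the sandbox.

```bash
# Hypothetical. post_brief <channel ID> <text>: prints the message ts on success.
post_brief() {
  # In the sandbox, SLACK_BOT_TOKEN is the placeholder; the real token is
  # substituted at egress.
  body=$(curl -sS https://slack.com/api/chat.postMessage \
    -H "Authorization: Bearer $SLACK_BOT_TOKEN" \
    --data-urlencode "channel=$1" \
    --data-urlencode "text=$2") || return 1

  # First check: the body must say ok.
  case $body in
    *'"ok":true'* | *'"ok": true'*) ;;
    *) echo "not posted: $body" >&2; return 1 ;;
  esac

  # Second check: the body must carry a ts.
  ts=$(printf '%s\n' "$body" | sed -n 's/.*"ts": *"\([0-9.]*\)".*/\1/p' | head -n 1)
  [ -n "$ts" ] || { echo "not posted: no ts in response" >&2; return 1; }
  echo "$ts"
}
```

Reading the body matters because Slack reports many errors, such as `not_in_channel`, with HTTP 200, so a successful `curl` exit does not mean the message was posted.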

## Files

```
agents/daily-brief/agent.md             model and tools in frontmatter, the run steps as the body
agents/daily-brief/deployment.md        schedule, time zone, budget, vault and memory stores; the first message as the body
agents/daily-brief/environment.yaml     the sandbox's network allowlist
agents/daily-brief/memory_store_*.yaml  your preferences (read-only to the agent) and the agent's state
agents/daily-brief/vault.yaml           the vault that holds the Slack and GitHub credentials (the container; credentials are added by setup.sh)
agents/setup.sh                         applies all of the above, adds the credentials, attaches the vault
preferences.example.md                  starting point for preferences.md
scripts/run.sh                          start a run now and show what happened
scripts/seed-preferences.sh             write preferences.md into the preferences store
scripts/reset-state.sh                  empty the state store after test runs
scripts/teardown.sh                     remove everything setup.sh created
slack/manifest.yaml                     the Slack app (two scopes: channels:history, chat:write)
claude-lock.json                        resource IDs, written by ant apply (git-ignored here)
```

## Things worth knowing

- **Dry run.** Set the `state` store to `access: read_only` in `deployment.md` and apply. The agent then posts nothing, prints the brief in its final message, and cannot move a bookmark.
- **Cost.** In our tests, a run on a busy day (two channels and two repositories with around 140 messages and 25 pull requests between them) cost about $1.50 on Claude Opus 5 and about $1.00 on Claude Sonnet 5; a run that found every source unreadable cost $0.15 to $0.30. Doubling the sources raised the cost by roughly a third rather than doubling it. Those tests predate the default model's move to Claude Sonnet 5.5, so check your own numbers: `scripts/run.sh` prints each run's cost. Change `model:` in `agent.md` to trade depth for cost.
- **Budget.** `deployment.md` caps each run at $5.00 (`amount: "500"` is cents, as a string). A run that reaches the cap pauses rather than fails, which from the channel looks like silence, so check the deployment's runs in the Console if a brief goes missing. Tighten the cap after a week of real runs.
- **Time zone.** The cron fires in the `timezone` from `deployment.md`, and the first message tells the agent which zone to use for dates. Change both together.
- **After testing**, `scripts/reset-state.sh` empties the state store so the first real run starts clean. `scripts/teardown.sh` removes all six resources when you are done with the quickstart.
- **Private channels** need the `groups:history` scope added to `slack/manifest.yaml`. Read the security notes first.
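
Two small sketches for the budget and time zone notes. Both helpers are hypothetical, and setting the cap at twice the most expensive run is an assumed margin, not a recommendation from our tests.

```bash
# Hypothetical. Reads run costs in dollars, one per line, and prints an
# amount line in cents. The 2x headroom is an assumption; pick your own.
suggest_cap() {
  awk '$1 + 0 > max { max = $1 + 0 } END { printf "amount: \"%.0f\"\n", max * 2 * 100 }'
}

# Hypothetical. Prints today's date in the given time zone.
today_in() {
  TZ=$1 date +%Y-%m-%d
}

printf '%s\n' 1.50 1.00 0.30 | suggest_cap   # amount: "300"
today_in UTC0
```

Comparing `today_in` for two distant zones shows why both settings must change together: for part of each day they disagree about which date "today's edition" is.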

## Security notes

The agent reads text other people wrote, and any of it can try to steer the agent. What limits the damage:

- **The GitHub token is the control on GitHub.** It is read-only, so a planted instruction cannot write to a repository even though every GitHub tool runs without approval.
- **The agent cannot edit your rules.** `preferences` is mounted read-only at the filesystem level. Treat `proposals.md` as untrusted text when you review it.
- **Slack posting is limited by membership, not by scope.** The bot token can post to any channel the bot is in, and the bot has to be in your source channels to read them. The run steps tell the agent to post only the brief and only to the destination, but that is a prompt rule, not an enforced one. Keep the bot out of channels it does not need. If your source channels are sensitive, use two Slack apps, stored as two vault credentials: a read-only one for sources and a `chat:write` one invited only to the destination.
- **The sandbox reaches only `slack.com` and the GitHub MCP server** (`environment.yaml`), and the toolset's `web_search` and `web_fetch`, which run outside the sandbox and are not bound by that allowlist, are disabled in `agent.md`. Together that leaves injected text no route out except the destination channel.
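
The two-app split can be sketched as one token per job. This is a minimal sketch: `SLACK_READ_TOKEN`, `SLACK_POST_TOKEN` and `slack_call` are hypothetical names, not something `setup.sh` creates.

```bash
# Hypothetical. slack_call <method> [curl arguments...]
# Assumes two vault placeholders: SLACK_READ_TOKEN (app with channels:history
# only) and SLACK_POST_TOKEN (app with chat:write, in the destination only).
slack_call() {
  method=$1
  shift
  case $method in
    conversations.history) token=$SLACK_READ_TOKEN ;;
    chat.postMessage)      token=$SLACK_POST_TOKEN ;;
    *) echo "unexpected method: $method" >&2; return 1 ;;
  esac
  curl -sS "https://slack.com/api/$method" -H "Authorization: Bearer $token" "$@"
}
```

The protection comes from each app's scopes and channel memberships, not from the wrapper, since the agent can always call `curl` directly. The read-only app would also need an invitation to the destination so the run can look for today's edition.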
