---
# The deployment: which agent runs, where, when, with which memory and which
# spending cap. The body below the frontmatter is the first message of every run.
name: Daily brief
agent: ./agent.md
environment_id: ./environment.yaml
schedule:
  type: cron
  expression: "32 7 * * 1-5" # weekdays at 07:32
  timezone: America/New_York # the zone the cron expression fires in; the body tells the agent which zone to use for dates
# The vault (vault.yaml) holds the Slack and GitHub credentials. A deployment
# takes vault IDs rather than a file reference, so once `ant apply` creates the
# vault, agents/setup.sh copies its ID from claude-lock.json into the next line.
vault_ids: []
resources:
  - path: ./memory_store_preferences.yaml
    access: read_only
    instructions: The reader's preferences. Re-read them every run. Never write here.
  - path: ./memory_store_state.yaml
    access: read_write # set to read_only for a dry run: the agent then posts nothing and prints the brief
    instructions: Your state. Bookmarks, ledger, notes, proposals, and run records.
budget:
  type: limit
  max_list_cost:
    amount: "500" # a string, in cents: "500" is $5.00 per run
    currency: USD
---

Write today's brief.
The reader's time zone is America/New_York. Work out every date in that zone.
Follow your run steps in order. Today's edition is titled "Daily brief, <weekday> <month> <day>".
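
The system clock may not be set to the reader's zone, so convert the time before you format the title. Here is a minimal sketch, assuming Python 3.9+ with time zone data installed, and assuming full English weekday and month names with an unpadded day. The helper name `brief_title` is hypothetical.

```python
from datetime import datetime, timezone
from zoneinfo import ZoneInfo

READER_ZONE = ZoneInfo("America/New_York")


def brief_title(now: datetime) -> str:
    """Hypothetical helper: build the edition title from a timezone-aware datetime."""
    # Convert first, so the weekday and day match the reader's calendar.
    local = now.astimezone(READER_ZONE)
    # Assumption: full weekday and month names, day without a leading zero.
    return f"Daily brief, {local:%A} {local:%B} {local.day}"


if __name__ == "__main__":
    print(brief_title(datetime.now(timezone.utc)))
```

For example, 02:00 UTC on January 1, 2025 is still the evening of December 31 in New York, so that title would read "Daily brief, Tuesday December 31".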
