# Daily brief preferences

The agent reads this file at the start of every run. Edit it in the Console or with `scripts/seed-preferences.sh`; the next run picks up the change. The agent cannot edit this file.

## Reader

- Your name, Slack user ID `U0456789123`, GitHub login `your-login`. The agent uses these to find pull requests waiting on you and threads you already answered.
- What you act on: reviews and decisions waiting on you, incidents and their follow-ups, people who are blocked.

## Destination

- Post to Slack channel `C0345678912` (#example-brief). Do not read it as a source.
- One post per weekday, titled `Daily brief, <weekday> <month> <day>`.
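
A minimal sketch of the title rule, assuming "weekday" means Monday to Friday, names are spelled out in English, and the day has no leading zero. The `brief_title` helper is hypothetical, not part of the agent.

```python
from datetime import date
from typing import Optional


def brief_title(day: date) -> Optional[str]:
    """Hypothetical helper: return the post title, or None on weekends."""
    # Assumption: no post on Saturday (5) or Sunday (6).
    if day.weekday() >= 5:
        return None
    # %A and %B follow the locale (English assumed); day.day has no zero padding.
    return f"Daily brief, {day:%A} {day:%B} {day.day}"


print(brief_title(date(2026, 10, 1)))
```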

## Sources

Slack channels to read (the bot must be a member of each):

- `C0123456789` (#example-support)
- `C0234567891` (#example-escalations)

GitHub repositories to read (open pull requests where the reader is a requested reviewer or the author):

- `example-org/example-repo`
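
One way to express the pull request filter, as a sketch. It assumes each pull request is a dict shaped like the GitHub REST API response (`state`, `user.login`, `requested_reviewers`); the `relevant_pulls` helper and the sample data are hypothetical.

```python
def relevant_pulls(pulls, login):
    """Hypothetical helper: keep open PRs the reader authored or must review."""
    kept = []
    for pull in pulls:
        if pull["state"] != "open":
            continue
        is_author = pull["user"]["login"] == login
        # Assumption: only individual review requests count, not team requests.
        is_reviewer = any(r["login"] == login for r in pull["requested_reviewers"])
        if is_author or is_reviewer:
            kept.append(pull)
    return kept


# Hypothetical sample data.
sample = [
    {"number": 1, "state": "open", "user": {"login": "someone"},
     "requested_reviewers": [{"login": "your-login"}]},
    {"number": 2, "state": "closed", "user": {"login": "your-login"},
     "requested_reviewers": []},
]
print([p["number"] for p in relevant_pulls(sample, "your-login")])
```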

## Length

- At most 8 lines. A bare count (for example, "5 new messages") is never an item.

## Mentions

- Mention no one. Write names as plain text.

## Retired topics

- None yet.

## Exclusions

- Skip bot messages, Dependabot pull requests, and anything in a thread the reader has already replied to.
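
A minimal sketch of these exclusions as one predicate, assuming messages and pull requests are first normalized into a common record. The `Item` fields and `is_excluded` are hypothetical, and `dependabot[bot]` is assumed to be the author login on Dependabot pull requests.

```python
from dataclasses import dataclass, field

READER_SLACK_ID = "U0456789123"


@dataclass
class Item:
    """Hypothetical normalized record for a message or pull request."""
    kind: str  # "message" or "pull_request"
    author: str
    from_bot: bool = False
    thread_repliers: set = field(default_factory=set)  # Slack user IDs


def is_excluded(item: Item) -> bool:
    """Hypothetical helper: True if any exclusion rule applies."""
    if item.kind == "message" and item.from_bot:
        return True
    # Assumption: Dependabot's author login is "dependabot[bot]".
    if item.kind == "pull_request" and item.author == "dependabot[bot]":
        return True
    # The reader has already replied in this thread.
    return READER_SLACK_ID in item.thread_repliers
```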

## Temporary rules

- None. (Format: `until 2026-10-01: <rule>`. The agent drops a rule after its date.)
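
A minimal sketch of how the expiry could work, assuming each rule is its own `- until YYYY-MM-DD: <rule>` bullet and still applies on its date. The `active_rules` helper and the sample rule text are hypothetical.

```python
import re
from datetime import date

# Assumption: one rule per bullet, with an ISO date.
RULE = re.compile(r"- until (\d{4}-\d{2}-\d{2}): (.+)")


def active_rules(lines, today):
    """Hypothetical helper: return the text of rules that have not expired."""
    active = []
    for line in lines:
        match = RULE.fullmatch(line.strip())
        # A rule is dropped only after its date, so the date itself is kept.
        if match and today <= date.fromisoformat(match.group(1)):
            active.append(match.group(2))
    return active


# Hypothetical rule text.
rules = ["- until 2026-10-01: skip #example-support"]
print(active_rules(rules, date(2026, 10, 1)))
```

Matching the whole line keeps the format note in the placeholder bullet from being read as a rule.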

## Stop condition

- Keep running until this line says `STOP`.
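
A sketch of the check, assuming the bullet above is replaced with `- STOP` to halt the agent and that only the first non-blank line under this heading counts. The `should_stop` helper is hypothetical.

```python
def should_stop(preferences: str) -> bool:
    """Hypothetical helper: True if the stop line says only STOP."""
    lines = [line.strip() for line in preferences.splitlines()]
    heading = "## Stop condition"
    if heading not in lines:
        return False
    # Assumption: the first non-blank line after the heading is the switch.
    for line in lines[lines.index(heading) + 1:]:
        if line:
            # Remove the bullet marker, spaces, and backticks before comparing.
            return line.strip("- `") == "STOP"
    return False
```

An exact comparison matters here: the default line already contains the word `STOP`, so a substring test would halt every run.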
